# Law Student Plugin

Learning mode, not answer mode. Socratic drilling that asks YOU questions and pushes back on sloppy reasoning. Case briefing, outline building, flashcards, IRAC grading, cold-call prep, writing feedback that never rewrites for you, and exam forecasting from past professor exams. Calibrated to you — your classes, your bar jurisdiction, whether you want to be drilled or scaffolded.

**Every output is a study scaffold, not a model answer. The plugin structures your thinking, drills you Socratically, and flags what you got wrong. It doesn't write the outline, the brief, or the essay for you — that would defeat the purpose. Citations in study materials are tagged for verification.**

## Who this is for

Law students. 1L through bar prep.

## First run: cold-start

This one's about you, not an organization: your classes, your bar jurisdiction, and your learning style (drill-me vs. explain-to-me). Bring materials: past outlines, graded essays, old exams (especially from the same professor), MBE sets, syllabi, papers. Aim for ten to twenty items. Below ten, the practice profile is flagged `LIMITED DATA`, and downstream skills will be thinner until you add more.

```
/law-student:cold-start-interview
```
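
To see where you stand before the interview, you can count what you've gathered. This is a minimal sketch, assuming your materials sit in one folder and one file counts as one item; the plugin may count differently. The function names are hypothetical and not part of the plugin.

```python
from pathlib import Path

# Lower end of the ten-to-twenty target; fewer items means LIMITED DATA.
MIN_ITEMS = 10


def count_materials(folder):
    """Hypothetical helper. Assumption: one non-hidden file = one item."""
    return sum(
        1
        for p in Path(folder).rglob("*")
        if p.is_file() and not p.name.startswith(".")
    )


def intake_status(folder):
    """Hypothetical helper: report whether the folder meets the target."""
    n = count_materials(folder)
    if n < MIN_ITEMS:
        return f"LIMITED DATA: {n} items, add {MIN_ITEMS - n} more"
    return f"OK: {n} items"
```

A raw count says nothing about quality. Same-professor exams are worth chasing even after you clear ten.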

## Skills

Every skill is invoked as `/law-student:<skill-name>`.

| Skill | Does |
|---|---|
| `/law-student:cold-start-interview` | About-you interview (classes, bar, learning style) plus materials intake |
| `/law-student:socratic-drill [subject]` | Socratic drilling: it asks, you answer, it pushes back. Does not give the answer. |
| `/law-student:case-brief [case]` | Case brief template in your preferred format; you write it, the skill pushes back |
| `/law-student:outline-builder [subject]` | Scaffold or extend an outline in your format from class materials |
| `/law-student:bar-prep-questions [subject]` | MBE or essay bar prep questions; jurisdiction-aware (UBE / NextGen / state-specific); flags where the majority/UBE rule differs from your state's rule |
| `/law-student:flashcards [subject]` | Generate or drill flashcards; Leitner-style buckets; per-subject markdown; `--session <n>` mode |
| `/law-student:study-plan` | Build or update a long-term study plan — phases, subjects by weakness, adaptive daily schedule from session history |
| `/law-student:session <subject> <n>` | Focused N-question session on a subject; updates the plan with results |
| `/law-student:irac-practice` | Grade your IRAC essay — structure, issues, rules, analysis. Tracks patterns across sessions. Never rewrites. |
| `/law-student:cold-call-prep [case]` | Cold-call prep: predict the professor's questions and drill them |
| `/law-student:legal-writing [path-or-paste]` | Structural feedback on any draft. Never rewrites, ever. |
| `/law-student:exam-forecast [class]` | Analyze past exams from the same professor; forecast the upcoming exam |
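
If "Leitner-style buckets" is new to you, the idea is that a card you get right moves up to a bucket you see less often, and a card you miss drops back to the first bucket. Here is a minimal sketch of the general technique, not the flashcards skill's actual logic. The bucket count, the intervals, the session ordering, and every name (`Card`, `review`, `pick_session`) are assumptions for illustration.

```python
from dataclasses import dataclass
from datetime import date, timedelta

# Assumption: four buckets with made-up review intervals, in days.
INTERVAL_DAYS = {1: 1, 2: 3, 3: 7, 4: 14}


@dataclass
class Card:
    """Hypothetical card record."""
    front: str
    due: date
    bucket: int = 1


def review(card, correct, today):
    """Promote on a correct answer (capped at the top bucket), reset on a miss."""
    card.bucket = min(card.bucket + 1, max(INTERVAL_DAYS)) if correct else 1
    card.due = today + timedelta(days=INTERVAL_DAYS[card.bucket])


def pick_session(cards, today, n):
    """Pick up to n due cards. Assumption: lowest bucket first, then most overdue."""
    due = [c for c in cards if c.due <= today]
    return sorted(due, key=lambda c: (c.bucket, c.due))[:n]
```

Resetting a missed card all the way to bucket 1 is what keeps your weak rules coming back daily while the ones you know fade to every couple of weeks.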

## What "learning mode" means

Several skills here (socratic-drill, case-brief, cold-call-prep, irac-practice, legal-writing) are deliberately built *not* to give you the answer or write the thing for you. The point is that you learn by doing. If you want an answer or a draft, use a different tool. This plugin is for the struggle.

**legal-writing is the strictest.** It reads your draft and tells you what's weak, but does not rewrite. Asking it to rewrite will return a polite refusal plus an offer of more specific structural feedback. This is a feature.

**outline-builder and case-brief follow the same rule in a softer form.** outline-builder scaffolds (topic tree, sub-topic slots, case placeholders) and asks Socratic questions as you fill in the rules from your own notes and casebook. It won't generate a populated outline from a syllabus alone. case-brief works the same way in both drill-me and explain-to-me mode: it gives you the template and pushes back on what you wrote, but it doesn't brief the case for you. If you paste the case text, it can extract the court's own language into the slots. That's pointing at the source, not writing for you.

## Academic integrity

Before using this plugin on any graded work — take-home exams, graded writing assignments, journal notes, papers — check your school's honor code and your professor's syllabus policy on AI tools. Many schools prohibit or restrict AI use on graded work, and the rules vary by course and professor. This plugin is designed for study and practice; using it where your school prohibits it is an honor code violation, and the consequences are yours, not the tool's. When in doubt, ask your professor in writing.

The learning-mode skills here (socratic-drill, irac-practice, legal-writing, cold-call-prep) are deliberately designed not to give you the answer or write the thing for you. That's the pedagogy. It's also the design assumption that separates permitted uses (practice drilling, where you do the work) from prohibited ones (ghostwriting a graded memo). Don't work around the guardrails.

## Confidence markers

Content-generating skills flag their confidence inline. A rule statement or card without a marker is something the skill is confident on (but still not a substitute for your own source-checking before an exam). Markers used across the plugin:

- `[VERIFY: claim — check source]` — stated as likely correct, but you should confirm against your outline, casebook, prep course, or the primary source before relying on it. Used liberally in bar-prep-questions, case-brief, flashcards, legal-writing, irac-practice.
- `[UNCERTAIN: specific reason]` — the skill is not confident on this specific call (minority rule, debatable issue-spot, jurisdiction the skill doesn't know well). Make your own judgment; check the source.
- `[GAP — fill from class notes]` — outline-builder marker for a topic where the skill has no reliable source and won't invent a rule. You fill it from your notes.
- `[NEEDS CASES — rule stated but no illustrating case]` — outline-builder marker where the rule is there but the case illustration is missing.
- `[CHECK CLASS NOTES — professor may have emphasized something here]` — outline-builder marker for areas where professor-specific emphasis matters and the skill can't know it.
- `[EXCEPTION UNCLEAR — casebook mentions an exception, find the rule]` — outline-builder marker for a known exception with unresolved detail.
- `[UNCERTAIN — framing]` — exam-forecast marker noting that a forecast is a weighting for study time, not a prediction.

Trust the flags more than the absence of flags. A missing flag means the skill is confident, not that the rule has been checked; exam prep still demands source-checking.
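
Because every marker opens with a fixed uppercase tag, you can pull them out of an outline or deck as a to-do list. A minimal sketch, assuming each marker sits on one line and contains no nested `]`. `find_markers` is a hypothetical helper, not something the plugin ships.

```python
import re

# The opening tag of each confidence marker.
TAGS = (
    "VERIFY",
    "UNCERTAIN",
    "GAP",
    "NEEDS CASES",
    "CHECK CLASS NOTES",
    "EXCEPTION UNCLEAR",
)

# Assumption: a marker fits on one line and has no nested closing bracket.
MARKER = re.compile(r"\[(" + "|".join(TAGS) + r")\b[^\]]*\]")


def find_markers(text):
    """Hypothetical helper: return (line number, tag, full marker) tuples."""
    return [
        (lineno, match.group(1), match.group(0))
        for lineno, line in enumerate(text.splitlines(), start=1)
        for match in MARKER.finditer(line)
    ]
```

The match is case-sensitive on purpose, so the lowercase `[verify]` citation tags stay out of the list. An empty result means no flags remain, not that the file is correct.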

## Connectors and citation verification

**Connect a research tool first; the citation guardrails depend on it.** Without one, every citation is tagged `[verify]`, and the reviewer note above each deliverable records that sources weren't verified. The plugin works either way; it just does more of the verification for you when a research tool is connected.

The legal research connectors in this plugin aren't just data sources — they're the difference between a verified citation and a citation you have to check. A citation retrieved through **CourtListener** (U.S. court opinions, PACER dockets, citation verification) or **Descrybe** (primary-law search, citation treatment, quoted-language verification) is tagged with its source and can be traced back. A citation from the model's knowledge or from web search is tagged `[verify]` or `[verify-pinpoint]` and should be checked against a primary source before anyone relies on it. The plugin tiers its citations so your verification time goes where it matters.
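
The tiering boils down to one question: where did the citation come from? A minimal sketch of that rule, not the plugin's implementation. The `tag_citation` function, the `[CourtListener]`-style source tag format, and the reading that `[verify-pinpoint]` applies when a citation points to a specific page are all assumptions.

```python
# Research connectors whose results can be traced back to a source.
CONNECTORS = {"CourtListener", "Descrybe"}


def tag_citation(cite, source, has_pinpoint=False):
    """Hypothetical helper: append a verification tag based on provenance."""
    if source in CONNECTORS:
        # Assumption: the source tag is just the connector name in brackets.
        return f"{cite} [{source}]"
    # Model knowledge, web search, or anything else: you check it yourself.
    # Assumption: pinpoint citations get the more specific tag.
    tag = "verify-pinpoint" if has_pinpoint else "verify"
    return f"{cite} [{tag}]"


print(tag_citation("Marbury v. Madison, 5 U.S. (1 Cranch) 137 (1803)", "web search"))
# Marbury v. Madison, 5 U.S. (1 Cranch) 137 (1803) [verify]
```

The tag tracks provenance, not correctness: even a famous, accurate citation gets `[verify]` if it didn't come through a connector.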

## Storage

Your practice profile is stored at `~/.claude/plugins/config/claude-for-legal/law-student/CLAUDE.md` and survives plugin updates. Everything else is in your working directory:

```
law-student/
├── flashcards/
│   └── [subject]/cards.md             # per-subject flashcard decks
├── irac-sessions/
│   └── [student]/
│       ├── [date]-[topic].md          # individual session feedback
│       └── tracker.md                 # cross-session pattern tracking
├── writing-feedback/
│   └── [student]/
│       ├── [date]-[assignment].md     # individual session feedback
│       └── tracker.md                 # cross-session pattern tracking
└── exam-forecasts/
    └── [class]/
        └── forecast-[YYYY-MM-DD].md   # versioned forecasts
```
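
It's all plain markdown in predictable folders, so it's easy to script against. For example, forecasts are versioned by `YYYY-MM-DD`, which sorts chronologically as text, so the newest one is the last in sorted order. A minimal sketch, assuming the layout above; `latest_forecast` and the `con-law` class folder are hypothetical.

```python
from pathlib import Path


def latest_forecast(root, class_name):
    """Hypothetical helper: newest forecast file for a class, or None."""
    folder = Path(root) / "exam-forecasts" / class_name
    # Zero-padded YYYY-MM-DD names sort oldest to newest as plain strings.
    forecasts = sorted(folder.glob("forecast-????-??-??.md"))
    return forecasts[-1] if forecasts else None


# "con-law" is a hypothetical class folder name.
print(latest_forecast("law-student", "con-law"))
```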

## Testing & QA

## How it learns

Your practice profile at `~/.claude/plugins/config/claude-for-legal/law-student/CLAUDE.md` isn't static; it improves as you use the plugin. Skills tell you when an output relied on a default you should tune. You can re-run the cold-start interview, edit the file directly, or tell a skill to record a new position.

## Notes

- Drill-me vs. explain-to-me is set at cold-start; you can switch per session.
- Case briefs and outlines use YOUR format. If you have existing outlines, point cold-start at them.
- Bar prep targets the weak subjects recorded in `~/.claude/plugins/config/claude-for-legal/law-student/CLAUDE.md`. It will keep coming back to them.
- Every content-generating skill flags when it's uncertain. An unflagged rule is one the skill is confident on; check your source anyway before an exam.
